# merchant-agent/runtime-messages-api (package `merchant_agent_runtime`)

The merchant agent's turn loop on the Messages API. `MerchantAgent` builds the static
prompt and tool array once. On each turn it prefetches the merchant context and memory
facts, streams the model's response, executes tool calls concurrently through
`merchant_agent.executor`, and yields events for the portal to render. The four example
APIs are host applications around it (`examples/demo_common/merchant.py`).
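
A minimal sketch of the shape of that loop, with streaming left out. `run_turn`, its four
callables, and the reply and event dicts are hypothetical stand-ins, not this package's API.

```python
import asyncio


async def run_turn(messages, model, execute, load_context, load_facts):
    """Hypothetical outline of one turn; all four callables are stand-ins."""
    context = await load_context()
    facts = await load_facts()
    messages.append({"role": "system", "content": f"{context}\n{facts}"})
    while True:
        reply = await model(messages)  # stand-in shape: {"text": str, "calls": [str]}
        messages.append({"role": "assistant", "content": reply})
        if not reply["calls"]:
            # No tool calls left: this round's text is the reply.
            yield {"type": "text", "text": reply["text"]}
            return
        for call in reply["calls"]:
            yield {"type": "tool_call", "name": call}
        # gather runs the calls concurrently and returns results in call order.
        results = await asyncio.gather(*(execute(call) for call in reply["calls"]))
        messages.append({"role": "user", "content": results})
```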

| Module | Holds |
|---|---|
| `orchestrator.py` | `MerchantAgent`: constructor, `stream_turn`, `update_memory` |
| `analysis.py` | `build_analysis_delegate` and `AnalysisRunner`, the loop behind `run_analysis` |

## Use

```python
from pathlib import Path

from commerce_common.streaming import to_sse
from merchant_agent import MerchantAgentConfig, MerchantSessionContext, MerchantSessionState
from merchant_agent_runtime import MerchantAgent

agent = MerchantAgent(
    backend=your_backend,                       # your MerchantBackend
    skills_dir=Path("merchant-agent/skills"),
    config=MerchantAgentConfig(brand_name="Your Store"),
    memory_store=your_store,                    # optional; a commerce_common.memory.MemoryStore
    client=your_client,                         # optional; see docs/deployment.md
)

state = MerchantSessionState()                  # keep per session: provenance and approval marks
session = MerchantSessionContext(session_id=sid, merchant_id=mid, operator=who)


async def handle_turn(messages, send):          # your handler; `send` writes to the portal
    async for event in agent.stream_turn(messages, session, state):
        send(to_sse(event))
    await agent.update_memory(messages, session)  # after the reply; extraction runs on memory_model
```

`messages` is the conversation so far, ending with the operator's message. The turn
appends its context (store context, memory facts, clock) as a system message, then its
assistant messages and tool results. It appends in place and edits nothing earlier, so
the host stores the list as is. `operator` is stamped on the changes the session stages.

The event types are listed in `commerce_common/streaming.py`. Among them:

- `ui` carries a validated, enriched payload.
- `ui_partial` carries a component while its call streams.
- `change_update` carries a change's whole record each time it moves (a successful
  `stage_*` call also sends the preview card).
- `progress` carries the analysis delegate's status lines while `run_analysis` runs.

A turn that the model declines, that runs past the context window, or that shows nothing
ends with an `error` event carrying a plain notice. An API or stream error instead
propagates out of `stream_turn`; the host catches it and emits the `error` event itself
(see `examples/demo_common/host.py`).
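
The host's side of that contract might look like the sketch below. `relay`, `broken_turn`,
and the dict-shaped events are stand-ins for illustration; the real
event types live in `commerce_common/streaming.py`.

```python
import asyncio
import logging


async def relay(events, send):
    """Hypothetical host helper: forward events, report a raised error as an event."""
    try:
        async for event in events:
            send(event)
    except Exception:
        logging.exception("turn failed")  # details go to the log, not the portal
        send({"type": "error"})  # stand-in for the `error` event


async def broken_turn():
    """Stand-in for stream_turn: one event, then a dropped stream."""
    yield {"type": "progress"}
    raise ConnectionError("stream dropped")


sent = []
asyncio.run(relay(broken_turn(), sent.append))
print([event["type"] for event in sent])  # ['progress', 'error']
```

The portal then handles one kind of failure: whether the turn or the host produced it, the
stream ends with an `error` event.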

## What the runtime adds to the executor

- After `max_tool_iterations` rounds, the last round runs without tools.
- Tool calls dispatch eagerly (`eager_tool_dispatch`): a call executes the moment its
  content block closes, while the model writes the rest of the round.
- Each model call carries a cache breakpoint on the newest persisted message
  (`rolling_conversation_cache`), placed on the outgoing request only.
- Every call, the analysis delegate's included, sends thinking in `thinking_mode` at
  `thinking_effort`.
- With `clear_tool_results_above_tokens` set, each turn-loop call also asks the API to
  clear old tool results from its copy of a long conversation. This is server-side context
  editing: the stored list is untouched, and the delegate's short conversation never
  carries the request.
- `eager_partial_frames` makes `ui_partial` frames go out on every visible change rather
  than only on structural changes.
- A call's `status` line goes out as the `tool_call` event's `label`.
- The reply's text comes from the turn's last round, after the components and the chips.
- A model earlier than 5.5 gets a different loop: the context as a second system block,
  forced grounding reads, the staging reminder, and a turn that ends on its chips
  (`round_closes_turn` in `commerce_common/turn.py`). That loop also compacts a long
  `messages` list: when `turn_complete` has a nonzero `results_cleared`, the host stores
  the whole list again. The "Earlier models" section of
  [`docs/deployment.md`](../../docs/deployment.md) compares the two loops.
- With `enable_analysis` set, `analysis.py` builds the `run_analysis` delegate; a run stops
  at `analysis_timeout_s`, and the executor allows `max_delegate_calls_per_turn` runs per turn.
- `extra_presentation_tools` and `extra_delegates` append a deployment's extensions.
- `agent.memory` is the agent's `MemoryRuntime`; a portal with its own memory routes reads
  and deletes through `agent.memory.store`.
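
One way to keep the rolling cache breakpoint on the outgoing request only, and to run the
last round without tools, is sketched below. `build_request` is hypothetical; the capped
last round's `tool_choice` is `none`, and that round and a session's first call carry no
breakpoint.

```python
import copy


def build_request(messages, tools, rounds_done, max_tool_iterations):
    """Hypothetical request builder; never mutates the stored `messages`."""
    outgoing = copy.deepcopy(messages)
    capped = rounds_done >= max_tool_iterations
    first_call = not any(m["role"] == "assistant" for m in outgoing)
    if not capped and not first_call:
        newest = outgoing[-1]
        if isinstance(newest["content"], str):
            # A breakpoint sits on a content block, so wrap plain text in one.
            newest["content"] = [{"type": "text", "text": newest["content"]}]
        newest["content"][-1]["cache_control"] = {"type": "ephemeral"}
    request = {"messages": outgoing, "tools": tools}
    if capped:
        # Keep the tool array but forbid calls on the last round.
        request["tool_choice"] = {"type": "none"}
    return request
```

Because the breakpoint lives on a copy, stored history never accumulates stale ones.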
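
Eager dispatch can be sketched as starting a task per closed tool block and collecting the
results when the round ends. `run_round` and the stream of already-closed blocks are
assumptions, and cleanup after a stream error is omitted.

```python
import asyncio


async def run_round(blocks, execute):
    """Hypothetical round: `blocks` yields each content block as it closes."""
    tasks = []
    async for block in blocks:
        if block["type"] == "tool_use":
            # Start the call now, without waiting for the rest of the round.
            tasks.append(asyncio.create_task(execute(block)))
    return await asyncio.gather(*tasks)


async def demo():
    log = []

    async def blocks():
        yield {"type": "tool_use", "name": "first"}
        await asyncio.sleep(0.01)  # the model is still writing
        log.append("model finished")

    async def execute(block):
        log.append(f"started {block['name']}")
        return block["name"]

    await run_round(blocks(), execute)
    return log


print(asyncio.run(demo()))  # ['started first', 'model finished']
```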
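
A host that saves only the new tail of `messages` needs one extra branch for the
earlier-model loop. In this sketch `persist_turn` and the list standing in for storage are
hypothetical; `results_cleared` is the value from `turn_complete`.

```python
import copy


def persist_turn(stored, messages, results_cleared):
    """Hypothetical host helper; `stored` stands in for the host's database."""
    if results_cleared:
        # Earlier messages were compacted, so the saved prefix is stale.
        stored[:] = copy.deepcopy(messages)
    else:
        # The turn only appended, so saving the new tail is enough.
        stored.extend(copy.deepcopy(messages[len(stored):]))
```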
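
The two limits on `run_analysis` combine roughly as below. `DelegateBudget` and its return
strings are hypothetical.

```python
import asyncio


class DelegateBudget:
    """Hypothetical per-turn guard: a call cap plus a timeout on each run."""

    def __init__(self, max_delegate_calls_per_turn, analysis_timeout_s):
        self.remaining = max_delegate_calls_per_turn
        self.timeout_s = analysis_timeout_s

    async def run(self, analysis):
        if self.remaining <= 0:
            return "refused: call limit reached"
        self.remaining -= 1
        try:
            # wait_for cancels the run once the timeout passes.
            return await asyncio.wait_for(analysis(), self.timeout_s)
        except asyncio.TimeoutError:
            return "stopped: timed out"


async def demo():
    turn_1 = DelegateBudget(max_delegate_calls_per_turn=1, analysis_timeout_s=0.01)
    first = await turn_1.run(lambda: asyncio.sleep(1))   # too slow
    turn_2 = DelegateBudget(max_delegate_calls_per_turn=1, analysis_timeout_s=0.01)
    await turn_2.run(lambda: asyncio.sleep(0))           # uses the one allowed call
    second = await turn_2.run(lambda: asyncio.sleep(0))  # over the cap
    return first, second


print(asyncio.run(demo()))  # ('stopped: timed out', 'refused: call limit reached')
```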

Host code sets the approval mark by writing `state.approved_change_ids`. That gate and the
others (fencing, provenance, guardrails, memory validation) live in `merchant_agent` and
`commerce_common`; [`docs/safety.md`](../../docs/safety.md) lists them.

Credentials: the default client reads `ANTHROPIC_API_KEY` (or a token and base URL) from
the environment. The tests need no credentials: `pytest merchant-agent/runtime-messages-api/tests`
scripts the model with `commerce_common.testing.FakeClient`.
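
Scripting the model generally means replaying canned replies in order and recording what
was sent. `ScriptedModel` below is a hypothetical illustration of that idea, not
`FakeClient`'s interface.

```python
import copy


class ScriptedModel:
    """Hypothetical test double: replays canned replies and records each request."""

    def __init__(self, replies):
        self._replies = list(replies)
        self.requests = []

    def respond(self, messages):
        # Snapshot the request, since the caller appends to `messages` in place.
        self.requests.append(copy.deepcopy(messages))
        return self._replies.pop(0)


model = ScriptedModel(["first", "second"])
print(model.respond([{"role": "user", "content": "hi"}]))  # first
```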
